# AI Governance Plugin

In-house AI governance counsel workflows: use case triage, AI impact assessments,
vendor AI review, and regulation-to-policy gap analysis. Built around a team practice profile
learned from your AI policy, a reference impact assessment, and your key vendor AI
agreements.

**Every output is a draft for attorney review (cited, flagged, and gated), not a legal conclusion.** The plugin does the work: it reads the documents, applies your playbook, finds the issues, and drafts the memo. A lawyer reviews, verifies, and decides. Citations are tagged by source so you know which ones came from a research tool and which ones need checking. Privilege markers are applied conservatively so nothing is waived by accident. Consequential actions (filing, sending, executing) are gated behind explicit confirmation.
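
A minimal sketch of the citation tagging and confirmation gate, for intuition only; it is not the plugin's code. The `Citation` type, the `"research_tool"` tag, the `DRAFT_ONLY` list, and both function names are hypothetical.

```python
from dataclasses import dataclass
from typing import Callable

# Hypothetical: actions that only produce a draft and need no confirmation.
DRAFT_ONLY = {"read", "analyze", "draft"}


@dataclass(frozen=True)
class Citation:  # hypothetical type
    text: str
    source: str  # hypothetical tag, e.g. "research_tool"


def needs_checking(citations: list[Citation]) -> list[Citation]:
    """Return every citation that did not come from a research tool."""
    return [c for c in citations if c.source != "research_tool"]


def may_proceed(action: str, confirm: Callable[[str], bool]) -> bool:
    """Allow draft-only actions; ask the lawyer about everything else."""
    if action in DRAFT_ONLY:
        return True
    return confirm(action)
```

Listing the safe actions rather than the risky ones makes the gate fail closed: an action nobody anticipated still requires confirmation.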

## Who this is for

| Role | Primary workflows |
|---|---|
| **Privacy counsel / AI governance counsel** | Impact assessments, vendor AI review, reg gap analysis |
| **Product counsel** | Use case triage, launch review with AI component |
| **GC / Legal ops** | AI policy governance, escalation, board-level issues |
| **Procurement / legal** | Vendor AI contract review |

## First run: the cold-start interview

The plugin interviews you to learn whether you are a builder, a deployer, or both; which
regulations actually apply; what your use case red lines are; and what a good impact
assessment looks like on your team. Then it reads your seed documents to learn your real
positions and house style.

```
/ai-governance-legal:cold-start-interview
```

## Commands

| Command | What it does |
|---|---|
| `/ai-governance-legal:cold-start-interview` | Cold-start interview — writes your practice profile |
| `/ai-governance-legal:ai-inventory [list \| add \| edit \| classify \| show]` | Manage the EU AI Act per-system inventory — track each system's role and risk tier |
| `/ai-governance-legal:use-case-triage [use case]` | Classify a use case against your registry (approved / conditional / never) |
| `/ai-governance-legal:aia-generation [use case]` | Run an AI impact assessment (AIA) in your house style |
| `/ai-governance-legal:vendor-ai-review [vendor/file]` | Review a vendor AI agreement against your positions |
| `/ai-governance-legal:reg-gap-analysis [regulation]` | Diff a new regulation or guidance against current policy/practice |
| `/ai-governance-legal:policy-monitor` | Weekly sweep for AI policy drift, or direct query for a proposed new practice |
| `/ai-governance-legal:policy-starter` | Draft a firm AI usage policy from published model policies, adapted to your practice profile (draft for attorney review) |
| `/ai-governance-legal:matter-workspace [new \| list \| switch \| close \| none]` | Manage matter workspaces (multi-client private practice only) |

## Skills

| Skill | Purpose |
|---|---|
| **cold-start-interview** | Writes `~/.claude/plugins/config/claude-for-legal/ai-governance-legal/CLAUDE.md` from interview + seed docs |
| **ai-inventory** | EU AI Act per-system inventory — role (provider, deployer, importer, distributor, authorized rep, product manufacturer) and risk tier per system |
| **use-case-triage** | Classifies use cases against the registry; flags missing assessments |
| **aia-generation** | AI impact assessment (AIA) in house format |
| **vendor-ai-review** | AI-specific vendor contract review against governance positions |
| **reg-gap-analysis** | New reg/guidance vs. current state, remediation plan |
| **policy-monitor** | Crawls outputs for practice drift; drafts AI policy language updates |
| **policy-starter** | Produces a first-draft AI usage policy sourced from published model policies (ABA, state bars, ILTA, CLOC, NIST, EU AI Act, peer policies), adapted to your practice profile — draft for attorney review, not a finished policy |
| **matter-workspace** | Create, list, switch, and close matter workspaces for multi-client practices; isolates each client/matter so context does not leak across them |
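
One way to picture an `ai-inventory` record is sketched here. The six roles come from the table; the six tier labels are the values the `ai-inventory` skill's record format lists, and the `AISystem` class, `unclassified` helper, and sample rows are hypothetical rather than the plugin's storage format.

```python
from dataclasses import dataclass
from enum import Enum
from typing import Optional


class Role(Enum):
    PROVIDER = "provider"
    DEPLOYER = "deployer"
    IMPORTER = "importer"
    DISTRIBUTOR = "distributor"
    AUTHORIZED_REP = "authorized_rep"
    PRODUCT_MANUFACTURER = "product_manufacturer"


class RiskTier(Enum):  # tier values from the ai-inventory record format
    PROHIBITED = "prohibited"
    HIGH_RISK = "high_risk"
    LIMITED = "limited"
    MINIMAL = "minimal"
    GPAI = "gpai"
    GPAI_SYSTEMIC = "gpai_systemic"


@dataclass
class AISystem:  # hypothetical record layout
    name: str
    role: Role
    tier: Optional[RiskTier] = None  # None until someone classifies it


def unclassified(inventory: list[AISystem]) -> list[str]:
    """Names of systems that still have no risk tier."""
    return [s.name for s in inventory if s.tier is None]


# Hypothetical sample rows; the tier shown is illustrative, not a legal conclusion.
inventory = [
    AISystem("resume screener", Role.DEPLOYER, RiskTier.HIGH_RISK),
    AISystem("lead scorer", Role.DEPLOYER),
]
print(unclassified(inventory))  # ['lead scorer']
```

Leaving the tier empty by default keeps an unreviewed system visible instead of silently treating it as low risk.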

## Quick start

### 1. Setup

```
/ai-governance-legal:cold-start-interview
```

Have these ready, if they exist: your AI or acceptable use policy, one prior impact assessment,
key vendor AI agreements, and your model inventory or approved tool list.

Your configuration is stored at `~/.claude/plugins/config/claude-for-legal/ai-governance-legal/CLAUDE.md` and survives plugin updates.
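
To confirm that setup wrote a profile, a quick check along these lines may help. The path is the one above; the function names are hypothetical, and, as in the skill's own cold-start check, a profile counts as configured only when it is populated, with no `[PLACEHOLDER]` markers and no `<!-- SETUP PAUSED AT: -->` comment.

```python
from pathlib import Path

# Path of the practice profile, relative to the home directory.
PROFILE = ".claude/plugins/config/claude-for-legal/ai-governance-legal/CLAUDE.md"


def profile_path(home: Path) -> Path:  # hypothetical helper
    return home / PROFILE


def setup_has_run(home: Path) -> bool:  # hypothetical helper
    """Configured means populated: no placeholder markers and no pause comment."""
    path = profile_path(home)
    if not path.is_file():
        return False
    text = path.read_text(encoding="utf-8")
    return (
        bool(text.strip())
        and "[PLACEHOLDER]" not in text
        and "SETUP PAUSED AT:" not in text
    )


print("profile found" if setup_has_run(Path.home()) else "run cold-start-interview")
```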

### 2. Triage a new use case

```
/ai-governance-legal:use-case-triage "Sales team wants to use AI to score leads automatically"
```

Output: risk tier, registry match or gap, required conditions, and whether an impact
assessment is needed.
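
A rough sketch of the triage logic, with a keyword lookup standing in for the skill's actual reading of your registry. The approved / conditional / never statuses come from this README and the standard / elevated / high tiers from the `use-case-triage` skill's output; the no-match default, red-line check, and assessment step follow the plugin's skill files, and the entries are hypothetical.

```python
from dataclasses import dataclass


@dataclass(frozen=True)
class Entry:  # hypothetical registry row
    keyword: str
    status: str
    risk_tier: str
    conditions: tuple[str, ...] = ()


# Hypothetical registry; the real one comes from your setup interview.
REGISTRY = [
    Entry("summarize meeting", "approved", "standard"),
    Entry("score leads", "conditional", "elevated", ("human review of scores",)),
    Entry("emotion recognition", "never", "high"),
]


def triage(use_case: str) -> dict:
    text = use_case.lower()
    matches = [e for e in REGISTRY if e.keyword in text]
    if not matches:
        # No registry match: default to conditional pending an impact assessment.
        return {"status": "conditional", "risk_tier": None, "conditions": (), "needs_aia": True}
    # Red lines are an automatic stop.
    entry = next((e for e in matches if e.status == "never"), matches[0])
    return {
        "status": entry.status,
        "risk_tier": entry.risk_tier,
        "conditions": entry.conditions,
        # A conditional result ends with an offer to run the impact assessment.
        "needs_aia": entry.status == "conditional",
    }


result = triage("Sales team wants to use AI to score leads automatically")
print(result["status"], result["needs_aia"])  # conditional True
```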

### 3. Run an impact assessment

```
/ai-governance-legal:aia-generation "AI-powered resume screening for HR"
```

Intake questions → impact assessment in your house format → policy consistency check →
mitigation conditions.
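
The last two steps (consistency check, then mitigation conditions) can be sketched as follows. The intake fields, policy rules, mitigation wording, and `check_against_policy` name are all hypothetical; in practice the rules would come from your own AI policy.

```python
# Hypothetical rules: (intake field, answer the policy requires, mitigation if unmet).
POLICY_RULES = [
    ("human_review", True, "Add human review before a candidate is rejected"),
    ("bias_tested", True, "Complete bias testing before launch"),
    ("vendor_trains_on_data", False, "Obtain a no-training commitment from the vendor"),
]


def check_against_policy(intake: dict[str, bool]) -> list[str]:
    """Return one mitigation condition per unmet policy rule."""
    # An unanswered question yields None, which never equals True or False,
    # so it counts as unmet.
    return [
        mitigation
        for field, required, mitigation in POLICY_RULES
        if intake.get(field) != required
    ]


# Hypothetical intake answers; "bias_tested" was left blank.
intake = {"human_review": True, "vendor_trains_on_data": False}
print(check_against_policy(intake))  # ['Complete bias testing before launch']
```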

### 4. Review a vendor AI agreement

```
/ai-governance-legal:vendor-ai-review openai-terms.pdf
```

Output: a term-by-term comparison against your positions, proposed redlines, and gaps to escalate.
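
A simplified sketch of how those outputs relate, assuming the agreement has already been reduced to one short value per term. The terms, positions, and `review` function are hypothetical and do not describe any real vendor's agreement.

```python
# Hypothetical house positions: term -> value you will accept.
POSITIONS = {
    "training on customer data": "prohibited",
    "output ownership": "customer",
    "model change notice": "30 days",
}


def review(vendor_terms: dict[str, str]) -> dict[str, list[str]]:
    """Sort each house position into match, redline, or escalate."""
    report: dict[str, list[str]] = {"match": [], "redline": [], "escalate": []}
    for term, position in POSITIONS.items():
        if term not in vendor_terms:
            # Assumption: silence in the agreement is a gap to escalate.
            report["escalate"].append(term)
        elif vendor_terms[term] == position:
            report["match"].append(term)
        else:
            report["redline"].append(f"{term}: {vendor_terms[term]} -> {position}")
    return report


# Hypothetical vendor terms; the agreement says nothing about model changes.
report = review({"training on customer data": "opt-out", "output ownership": "customer"})
```

Iterating over your positions rather than the vendor's clauses is what surfaces terms the agreement leaves out.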

## Plugin triangle: AI governance ↔ product counsel ↔ privacy

These three plugins are designed to work together. AI governance is the third leg.

- **Product counsel** detects when a launch has an AI component → hands off to
  `/ai-governance-legal:use-case-triage` and `/ai-governance-legal:aia-generation`
- **Privacy** detects when an AI use case involves personal data → routes it to its own
  `/privacy-legal:pia-generation`, if the privacy plugin is installed
- **AI governance** detects when an impact assessment raises data protection issues →
  hands off to `/privacy-legal:pia-generation`, if the privacy plugin is installed

The handoff is explicit: each plugin flags when another one is needed and states what
question to answer there.
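
The routing rules above can be sketched as a small function that pairs each command with the question to answer there. The slash commands come from this README; the flags, question wording, and `handoffs` function are hypothetical.

```python
def handoffs(
    has_ai_component: bool,  # hypothetical flag
    raises_data_protection: bool,  # hypothetical flag
    installed: set[str],
) -> list[tuple[str, str]]:
    """Return (command, question to answer there) for each handoff needed."""
    steps = []
    if has_ai_component:
        steps.append(("/ai-governance-legal:use-case-triage",
                      "Is this use case approved, conditional, or never?"))
        steps.append(("/ai-governance-legal:aia-generation",
                      "What mitigation conditions apply?"))
    # The privacy handoff only happens when that plugin is installed.
    if raises_data_protection and "privacy-legal" in installed:
        steps.append(("/privacy-legal:pia-generation",
                      "What data protection risks does this processing create?"))
    return steps


for command, question in handoffs(True, True, {"privacy-legal"}):
    print(f"{command}: {question}")
```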

## File structure

```
ai-governance-legal/
├── CLAUDE.md
├── README.md
└── skills/
    ├── cold-start-interview/
    ├── use-case-triage/
    ├── aia-generation/
    ├── vendor-ai-review/
    ├── reg-gap-analysis/
    ├── policy-monitor/
    ├── policy-starter/
    └── matter-workspace/
```

## How it learns

Your practice profile at `~/.claude/plugins/config/claude-for-legal/ai-governance-legal/CLAUDE.md` isn't static — it improves as you use the plugin. Skills tell you when an output used a default you should tune. The `policy-monitor` agent watches for drift between your AI governance policy and your practice and proposes updates. You can re-run setup, edit the file directly, or tell a skill to record a new position.
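
A minimal sketch of the drift idea, assuming each past output has been tagged with the practices it relied on. The tags, the `find_drift` function, and the repeat threshold are hypothetical; plain tag counting stands in for however the skill actually compares text.

```python
from collections import Counter


def find_drift(
    policy_covers: set[str],
    outputs: list[set[str]],
    min_repeats: int = 2,  # assumption: a one-off is an exception, not drift
) -> list[str]:
    """Practices that recur across outputs but are missing from the policy."""
    counts = Counter(practice for output in outputs for practice in output)
    return sorted(
        practice
        for practice, n in counts.items()
        if n >= min_repeats and practice not in policy_covers
    )


# Hypothetical tags from three past outputs.
policy = {"human review"}
outputs = [
    {"human review", "vendor audit right"},
    {"vendor audit right"},
    {"one-off waiver"},
]
print(find_drift(policy, outputs))  # ['vendor audit right']
```

Each item returned would be a candidate for new policy language, subject to attorney review.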

## Notes

- Gap analysis (`reg-gap-analysis`) handles incoming regulations; policy monitor (`policy-monitor`) handles internal practice drift. Different tools for different directions of change.
- The policy monitor sweep requires an outputs folder (configured during setup). Direct-query mode works without it.
- Use case triage is only as good as the registry. Spend the setup interview getting
  the red lines right — they drive everything.
- Impact assessment format comes from your seed assessment. If you didn't provide one
  during setup, `aia-generation` uses a baseline structure; re-run setup with a reference assessment to improve it.
- Builder and deployer obligations are treated separately. If you're both, the skills
  ask which hat you're wearing for each task.
- Gap analysis is manual (you point it at a regulation or guidance doc). For automated
  monitoring, pair it with the `regulatory-legal` plugin, if installed.
- The `## Company profile` section is the first block of `~/.claude/plugins/config/claude-for-legal/ai-governance-legal/CLAUDE.md` by convention. If
  you run other `-counsel` plugins, you can copy it across rather than re-entering
  the same context.
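
Copying `## Company profile` by hand works fine; a small helper like this sketch could also pull it out. It assumes the section runs until the next `#` or `##` heading, and the `extract_section` name and sample text are hypothetical.

```python
from typing import Optional


def extract_section(markdown: str, heading: str) -> Optional[str]:
    """Return the heading line plus its body, or None if the heading is absent."""
    lines = markdown.splitlines()
    if heading not in lines:
        return None
    start = lines.index(heading)
    # Assumption: the section ends at the next level-1 or level-2 heading,
    # so level-3 subsections stay inside it.
    end = next(
        (i for i in range(start + 1, len(lines)) if lines[i].startswith(("# ", "## "))),
        len(lines),
    )
    return "\n".join(lines[start:end]).rstrip() + "\n"


# Hypothetical profile text; in practice, read it from CLAUDE.md.
sample = "## Company profile\nBuilder and deployer.\n\n## Red lines\nNone yet.\n"
print(extract_section(sample, "## Company profile"))
```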
